# Phase 1 — Enumeration

## When

`progress.json` doesn't exist OR `current_phase == "enumeration"`.
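
A minimal sketch of this entry check, assuming `progress.json` is a JSON object
stored in `<workdir>/waypoints`. The function name `should_enumerate` is
hypothetical.

```python
import json
from pathlib import Path


def should_enumerate(workdir: Path) -> bool:
    """Hypothetical helper: return True when Phase 1 should run."""
    # Assumption: the file is a JSON object under <workdir>/waypoints.
    progress = workdir / "waypoints" / "progress.json"
    if not progress.exists():
        return True  # no progress recorded yet, so start with enumeration
    state = json.loads(progress.read_text(encoding="utf-8"))
    return state.get("current_phase") == "enumeration"
```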

## Objective

Find ALL potential competitors for the subject asset. Be exhaustive: it's
better to include too many than to miss a key competitor.

## Subject asset

Start by profiling the subject asset from sources: company, target, mechanism,
stage in the indication and region, key clinical data and any stated
development timeline. Tiering and every later comparison depend on this
profile, so don't fill it in from memory. If the subject asset can't be
identified, stop and ask the user. On an unattended run, say why in
`iteration_notes` in `progress.json` and end the run.
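
A minimal sketch of both rules: listing profile fields that are still empty,
including `sources`, and recording the reason when an unattended run ends. The
field names follow `waypoint-schemas.md`. Both function names are hypothetical.

```python
import json
from pathlib import Path

# The subject_asset fields in enumeration.json. The region is part of "stage".
PROFILE_FIELDS = (
    "name", "company", "indication", "target", "mechanism",
    "stage", "key_data", "stated_timeline", "sources",
)


def missing_fields(profile: dict) -> list[str]:
    """Hypothetical helper: fields that are absent or empty."""
    # "sources" is a list, so an empty list is reported as missing too.
    return [name for name in PROFILE_FIELDS if not profile.get(name)]


def record_unattended_stop(workdir: Path, reason: str) -> None:
    """Hypothetical helper: append the reason for stopping to progress.json."""
    path = workdir / "waypoints" / "progress.json"
    path.parent.mkdir(parents=True, exist_ok=True)
    state = json.loads(path.read_text(encoding="utf-8")) if path.exists() else {}
    state.setdefault("complete", False)
    state.setdefault("output_file", None)
    # Keep the phase set so that a newly created file still means "enumeration".
    state.setdefault("current_phase", "enumeration")
    # iteration_notes is a string: add to it and keep what is already there.
    notes = state.get("iteration_notes", "")
    state["iteration_notes"] = f"{notes}\n{reason}" if notes else reason
    path.write_text(json.dumps(state, indent=2), encoding="utf-8")
```

Setting `current_phase` matters here: once `progress.json` exists, a file
without that key would no longer meet the entry condition for this phase.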

## Target information

For each competitor, capture:

- Drug name (generic and brand if applicable)
- Company/sponsor
- Target and mechanism class
- Development stage in the subject asset's indication and the region it
  applies to, with its source. Record a higher stage in another indication or
  region separately, so that a drug marketed elsewhere but in Phase II here
  reads as Phase II
- Category (`same_target`, `target_specific_soc`, `baseline_soc`,
  `adjacent_mechanism`, `other_pipeline`, `withdrawn_failed`)
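
A minimal sketch of one such record, showing how the stage in the subject
indication stays separate from a higher stage elsewhere. The category values
come from the list above and the field names come from `waypoint-schemas.md`,
which defines the full schema. The class name and sample values are
hypothetical.

```python
from dataclasses import dataclass, field

CATEGORIES = {
    "same_target", "target_specific_soc", "baseline_soc",
    "adjacent_mechanism", "other_pipeline", "withdrawn_failed",
}


@dataclass
class Competitor:
    """Field names from waypoint-schemas.md; see it for the full schema."""
    name: str
    company: str
    target: str
    mechanism: str
    category: str
    stage: str  # the subject asset's indication only
    stage_region: str
    stage_source_url: str
    aliases: list[str] = field(default_factory=list)  # code, brand or partner names
    other_stages: str = "none"

    def __post_init__(self) -> None:
        # Reject any category outside the fixed list.
        if self.category not in CATEGORIES:
            raise ValueError(f"unknown category: {self.category}")


# Placeholder values: marketed in another indication, Phase II in this one.
example = Competitor(
    name="drug-x", company="sponsor-a", target="target-1",
    mechanism="class-1", category="other_pipeline",
    stage="Phase II", stage_region="US", stage_source_url="[URL]",
    other_stages="Marketed in other indication (EU)",
)
```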

## Stopping condition

**Search until saturation, within the budget in SKILL.md.** You're done when
additional searches stop yielding new competitors, or when enumeration has used
its share of the budget. In the second case, note in `anomaly_flags` which of
the strategies below were not tried. Saturation means:

1. You've tried multiple search strategies:
   - Trial registry search by indication (paged through all results)
   - ChEMBL target and drug search by the subject's target AND related pathway
     targets
   - Web search for competitive landscape overviews
   - Web search for treatment guidelines (to find the standard of care, SOC)
   - Sponsor searches for known players in the space

2. Cross-validation searches return no new names:
   - "[indication] competitive landscape [current year]" → no new drugs
   - "[target] pipeline" → no new programs
   - Names from web results are all already in your list

3. You've captured competitors across the full landscape:
   - Same target (direct competitors)
   - Same mechanism class (target-specific SOC)
   - Different mechanisms, same patients (baseline SOC, adjacent)
   - Pipeline across stages (Phase I/II/III)
   - Withdrawn, discontinued or failed programs (`withdrawn_failed`)
   - Programs run or approved only outside the US, and programs from private
     companies and academic sponsors

If you find new competitors, keep searching while budget remains. If the
strategies above have been tried and searches return only drugs you've already
listed, you've reached saturation.
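
The stopping rule can be sketched as a loop that repeats every strategy until a
full pass adds no new name or the budget runs out. It assumes each strategy is
a function from the names known so far to the names it finds. `budget_left`
stands in for the check against the budget in SKILL.md. The function name and
flag wording are hypothetical.

```python
from typing import Callable

# Assumption: a strategy takes the names known so far and returns names found.
Strategy = Callable[[set[str]], set[str]]


def search_until_saturated(
    strategies: dict[str, Strategy], budget_left: Callable[[], bool]
) -> tuple[set[str], bool, list[str]]:
    """Hypothetical helper: return (names, saturated, anomaly_flags)."""
    found: set[str] = set()
    tried: set[str] = set()
    while True:
        added = False
        for name, search in strategies.items():
            if not budget_left():
                # Out of budget: flag the strategies that never ran.
                flags = [f"not tried: {n}" for n in strategies if n not in tried]
                return found, False, flags
            tried.add(name)
            new = search(set(found)) - found
            added = added or bool(new)
            found |= new
        if not added:
            return found, True, []  # a full pass produced nothing new


# Placeholder strategies: the sponsor search depends on an earlier registry hit.
demo: dict[str, Strategy] = {
    "registry": lambda known: {"drug-a", "drug-b"},
    "sponsor": lambda known: {"drug-c"} if "drug-b" in known else set(),
}
```

The loop only tests for new names. Whether the list covers the full landscape
(condition 3) still needs a separate review.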

## Tools guidance

**Licensed data**, where the user has it, is the preferred starting point for
pipeline and competitor data.

**Trial registry** (primary source):

- Search by indication to get the indication-wide pipeline
- Filter by intervention for SOC drugs
- Search by sponsor for known players' programs in the space
- Page through results to get complete lists
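
A minimal sketch of paging to the end of a result set, assuming token-based
pagination. `fetch_page` is a hypothetical stand-in for whichever registry tool
is available, not a real API call.

```python
from typing import Callable, Optional

# Assumption: a page request returns (records, token for the next page or None).
FetchPage = Callable[[str, Optional[str]], tuple[list[str], Optional[str]]]


def fetch_all(fetch_page: FetchPage, query: str) -> list[str]:
    """Hypothetical helper: collect records from every page of one query."""
    records: list[str] = []
    token: Optional[str] = None  # None requests the first page
    while True:
        page, token = fetch_page(query, token)
        records.extend(page)
        if token is None:  # no next-page token, so this was the last page
            return records


# Placeholder registry with two pages, keyed by page token.
PAGES = {None: (["trial-1", "trial-2"], "page-2"), "page-2": (["trial-3"], None)}
trials = fetch_all(lambda query, token: PAGES[token], "example indication")
```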

**Beyond ClinicalTrials.gov** (programs a US-centered search misses):

- Other registries: the WHO ICTRP search portal, which pools national and
  regional registries, then the EU's CTIS, China's CDE drug trial platform
  (chinadrugtrials.org.cn) and ChiCTR, or Japan's jRCT
- Products approved only outside the US: check EMA, Japan's PMDA and China's
  NMPA, or the sponsor's own announcement
- Private companies and academic sponsors: these often have no public
  filings, so look at conference abstracts, sponsor pipeline pages and recent
  review articles
- Licensed and partnered programs: the same molecule can carry a different
  code name and sponsor in each region. Record these as `aliases` so that it
  is counted once
- Generics and biosimilars of the SOC that could arrive before the subject
  asset's likely launch

Reach these sites through a search and use the address it returns; don't build
URLs for them. If one can't be reached or read, note it in `anomaly_flags`, so
that it shows in the report's Gaps, and don't count it as searched.
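
The `aliases` rule for licensed and partnered programs can be sketched as
merging any records that share a name, ignoring case. The function name and the
sample names are hypothetical, and the sketch merges names only.

```python
def merge_by_alias(records: list[dict]) -> list[dict]:
    """Hypothetical helper: collapse records that share any name or alias."""
    groups: list[dict[str, str]] = []  # each maps casefolded name -> display name
    for record in records:
        # "name" and "aliases" are the keys from waypoint-schemas.md.
        names = [record["name"], *record.get("aliases", [])]
        current = {n.casefold(): n for n in names}
        combined: dict[str, str] = {}
        unrelated = []
        for group in groups:
            if group.keys() & current.keys():
                combined.update(group)  # one record can link several groups
            else:
                unrelated.append(group)
        for key, name in current.items():
            combined.setdefault(key, name)  # keep the spelling seen first
        groups = unrelated + [combined]
    merged = [list(group.values()) for group in groups]
    return [{"name": names[0], "aliases": names[1:]} for names in merged]


# Placeholder names: the third record shows that both regional codes are one drug.
programs = merge_by_alias([
    {"name": "CODE-A"},
    {"name": "CODE-B"},
    {"name": "drug-x", "aliases": ["code-a", "CODE-B"]},
])
```

A fuller version would also carry each region's sponsor and stage into the
merged record.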

**ChEMBL** (target/mechanism enumeration):

- Target search by the subject's target AND pathway targets
- Drug and mechanism lookups to identify same-target programs and mechanism
  class
- Compound search for known SOC molecules

**Web search** (gap filling):

- "[indication] discontinued program" and "[target] trial terminated" for
  withdrawn and failed programs
- "[indication] competitive landscape" for overview
- "[indication] treatment guidelines" for SOC identification
- "[target] inhibitor pipeline" for same-target programs
- "[indication] phase 3 pipeline [current year]" for recent entrants
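
A minimal sketch that fills in these query templates. The function name and
the purpose labels are hypothetical, and the year is assumed to come from the
system clock unless one is passed in.

```python
from datetime import date
from typing import Optional

# Templates from the list above, grouped under hypothetical purpose labels.
TEMPLATES = {
    "withdrawn": ["{indication} discontinued program", "{target} trial terminated"],
    "overview": ["{indication} competitive landscape"],
    "soc": ["{indication} treatment guidelines"],
    "same_target": ["{target} inhibitor pipeline"],
    "recent": ["{indication} phase 3 pipeline {year}"],
}


def build_queries(
    indication: str, target: str, year: Optional[int] = None
) -> dict[str, list[str]]:
    """Hypothetical helper: return the filled-in queries for each purpose."""
    year = year or date.today().year  # assumption: default to the current year
    return {
        purpose: [t.format(indication=indication, target=target, year=year) for t in group]
        for purpose, group in TEMPLATES.items()
    }
```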

## Threat levels

Assign a threat level to each competitor (1=highest priority for research). If
a competitor fits more than one level, use the highest-priority
(lowest-numbered) one its target, mechanism class or stage reaches. The "ahead
of the subject asset" test applies only to programs with the same target or
mechanism class. Withdrawn, discontinued or failed programs are the exception:
they are never Level 1, whatever their target or stage, and follow the rule
under Level 4.

**Level 1** (direct threats — must research exhaustively):

- Same target programs that are still active, at any stage
- Target-specific SOC (marketed competitors with same mechanism)
- Phase III programs, and programs under regulatory review, in the indication
- Drugs approved in the indication and in current use that a patient could get
  instead of the subject asset, whatever their mechanism. Count approved
  biosimilars and generics with their originator, not separately. Older
  generics that patients usually try first are the exception, unless they
  share the subject asset's target or mechanism: see Baseline SOC under
  Level 2.
- Same target or mechanism class programs ahead of the subject asset

**Level 2** (important context — moderate research):

- Phase II programs
- Adjacent mechanism programs (Phase II+)
- Baseline SOC therapies: treatments the subject asset would be added to or
  used after, such as methotrexate in rheumatoid arthritis, and approved drugs
  now little used. Older generics that patients usually try before newer drugs,
  such as modafinil in narcolepsy or allopurinol in gout, stay here even if
  they are also an alternative, unless they share the subject asset's target
  or mechanism. Then they are Level 1 as target-specific SOC, such as
  allopurinol for a new xanthine oxidase inhibitor. Any other drug in current
  use that is also an alternative to the subject asset is Level 1.

**Level 3** (awareness — brief coverage):

- Phase I programs (other than same target)
- Early adjacent mechanism programs

**Level 4** (catalog only — list but minimal research):

- Preclinical programs (other than same target)
- Withdrawn, discontinued or failed programs, unless their failure bears
  directly on the subject asset (then Level 2)
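
The four levels can be sketched as ordered checks, where the first match wins.
The stage labels come from `waypoint-schemas.md`, and the flag names are
hypothetical.

```python
from dataclasses import dataclass


@dataclass
class Program:
    """Hypothetical flags; stage is the stage in the subject's indication."""
    stage: str  # Preclinical, Phase I, Phase II, Phase III, Under review, Marketed
    same_target: bool = False
    same_class: bool = False            # same mechanism or mechanism class
    ahead: bool = False                 # ahead of the subject asset
    early_adjacent: bool = False        # early adjacent mechanism program
    withdrawn: bool = False             # withdrawn, discontinued or failed
    failure_relevant: bool = False      # failure bears directly on the subject
    current_alternative: bool = False   # in current use, could replace the subject
    older_first_generic: bool = False   # older generic usually tried first


def threat_level(p: Program) -> int:
    """Hypothetical helper: return 1 (highest priority) to 4."""
    if p.withdrawn:  # checked first, since these are never Level 1
        return 2 if p.failure_relevant else 4
    if p.same_target:  # active same-target programs, any stage
        return 1
    if p.stage == "Marketed":
        if p.same_class:  # target-specific SOC
            return 1
        if p.current_alternative and not p.older_first_generic:
            return 1
        return 2  # baseline SOC
    if p.stage in ("Phase III", "Under review"):
        return 1
    if p.same_class and p.ahead:
        return 1
    if p.stage == "Phase II":
        return 2
    if p.stage == "Phase I" or p.early_adjacent:
        return 3
    return 4


# Allopurinol in gout: Level 2 as an older first-try generic, but Level 1
# when the subject asset is a new xanthine oxidase inhibitor.
as_baseline = Program("Marketed", current_alternative=True, older_first_generic=True)
as_same_target = Program("Marketed", same_target=True, same_class=True,
                         current_alternative=True, older_first_generic=True)
```

Flags such as `failure_relevant` and `older_first_generic` are judgments made
from sources. The function only fixes the order in which they apply.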

## Outputs

1. Create the `<workdir>/waypoints` directory
2. Write `waypoints/enumeration.json` with all competitors (schema in
   `waypoint-schemas.md`)
3. **Checkpoint with the user** before proceeding to Phase 2
4. Once the user continues, set `current_phase="research"` in
   `waypoints/progress.json`
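
A minimal sketch of these four steps in order. `confirm` is a hypothetical
stand-in for the user checkpoint, and the top-level `subject_asset` and
`competitors` keys come from `waypoint-schemas.md`, which defines the full
layout.

```python
import json
from pathlib import Path
from typing import Callable


def finish_enumeration(
    workdir: Path,
    subject_asset: dict,
    competitors: list[dict],
    confirm: Callable[[], bool],
    note: str,
) -> bool:
    """Hypothetical helper: write outputs, then advance only on confirmation."""
    waypoints = workdir / "waypoints"
    waypoints.mkdir(parents=True, exist_ok=True)  # step 1

    # Step 2: the subject profile and the competitors go in one file.
    payload = json.dumps(
        {"subject_asset": subject_asset, "competitors": competitors}, indent=2
    )
    (waypoints / "enumeration.json").write_text(payload, encoding="utf-8")

    if not confirm():  # step 3: progress.json is left untouched
        return False

    # Step 4: change the phase and keep any other keys already in the file.
    progress = waypoints / "progress.json"
    state = json.loads(progress.read_text(encoding="utf-8")) if progress.exists() else {}
    state.setdefault("complete", False)
    state.setdefault("output_file", None)
    state["current_phase"] = "research"
    # Add to iteration_notes at each write and keep what is already there.
    notes = state.get("iteration_notes", "")
    state["iteration_notes"] = f"{notes}\n{note}" if notes else note
    progress.write_text(json.dumps(state, indent=2), encoding="utf-8")
    return True
```

Writing `enumeration.json` before the checkpoint keeps the list on disk even if
the user stops there.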
