# Phase 2 — Research

## When

`current_phase == "research"`.

## Objective

Gather detailed information on the subject asset and on each competitor, using
subagents as SKILL.md sets out. Scale depth to threat level: Level 1 gets
exhaustive coverage, Level 4 gets minimal coverage.

## Target information

**Subject asset** (at Level 1 depth, for its row in the main table):

- Efficacy with SPECIFIC NUMBERS for each reported trial, with the
  population, line of therapy and comparator
- Safety with INCIDENCE RATES
- Dosing and route (dose, frequency, route of administration), as approved
  or as used in the latest trial
- Stage in the indication and region, and the next stated milestone, each
  with its source

For each competitor, gather (depth varies by threat level):

**All competitors**:

- Mechanism of action (detailed)
- Development stage and timeline

**Landscape (once, not per competitor)**:

- What the current standard of care (SOC) achieves, including the share of
  patients reaching treatment goals
- Unmet needs
- Approved and in-development combinations
- Why withdrawn or failed programs stopped

**Level 1–2 (marketed and late-stage)**:

- Efficacy with SPECIFIC NUMBERS (response rates, confidence intervals,
  p-values) for each pivotal trial, with the population, line of therapy and
  comparator
- Safety with INCIDENCE RATES (not just "common AEs")
- Dosing and route (dose, frequency, route of administration)
- Limitations and unmet needs
- Commercial context from public filings (if marketed)
- Head-to-head data (if available)

**Level 1 same-target**:

- How the mechanism differs from the subject asset's
- Competitive threat assessment
- Timeline risk (which program is ahead in development)

**Level 3–4 (early-stage)**:

- Mechanism differentiation
- Key differentiator if notable
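
The per-competitor lists stack: a marketed, same-target Level 1 competitor
needs three of them. A minimal sketch of that stacking, using the items from
the lists above (the `findings.json` keys are in `waypoint-schemas.md`):

```python
ALL_COMPETITORS = ["mechanism of action", "stage and timeline"]
LEVEL_1_2 = ["efficacy", "safety", "dosing and route",
             "limitations and unmet needs"]
SAME_TARGET = ["mechanism vs subject asset", "threat assessment",
               "timeline risk"]
LEVEL_3_4 = ["mechanism differentiation"]


def required_items(level, marketed=False, same_target=False):
    """Return the items one competitor needs at its threat level."""
    if level not in (1, 2, 3, 4):
        raise ValueError(f"unknown threat level: {level}")
    items = list(ALL_COMPETITORS)  # copy, so the shared list is not mutated
    if level <= 2:
        items += LEVEL_1_2
        if marketed:
            items.append("commercial context")  # from public filings
        if level == 1 and same_target:
            items += SAME_TARGET
    else:
        items += LEVEL_3_4
    return items


print(required_items(3))
# ['mechanism of action', 'stage and timeline', 'mechanism differentiation']
```

Head-to-head data and the key differentiator are left out of the required set
because they are gathered only when available or notable. The landscape items
are left out because they are gathered once.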

## Stopping condition

Stop when all four coverage targets are met, or when the budget is reached:

- Subject asset: efficacy, safety, dosing and route researched, or those
  data confirmed not public
- Level 1 competitors: 100% researched with efficacy/safety data, or those
  data confirmed not public
- Level 2 competitors: ≥90% researched
- Level 3–4 competitors: at least identified, with mechanism
- Budget: once the budget in SKILL.md is reached, stop, record each competitor
  still short of its level under `gaps`, and go on to Phase 3 with
  `current_phase="synthesis"`, gaps and all. A map with stated gaps is worth
  more than research with no map
- No placeholder text (TBD, Unknown) for Level 1–2 efficacy/safety. Write
  "Not publicly available" only after checking the canonical source AND
  running at least one search aimed at disproving it, as the anti-fabrication
  protocol and Absence_Claims in `00-research-standards.md` require. For trial
  results, ClinicalTrials.gov often has none posted when a paper or abstract
  exists, so search PubMed, conference abstracts and sponsor press releases
  too. Only then does the entry count as researched rather than as a gap
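
These rules can be sketched as one check. This is a minimal sketch: the class,
field and function names are hypothetical, it assumes "researched" at Level 2
means efficacy and safety are both researched (as at Level 1), and it assumes a
level with no competitors counts as covered.

```python
from dataclasses import dataclass

PLACEHOLDERS = {"", "tbd", "unknown"}
NOT_PUBLIC = "Not publicly available"


@dataclass
class Finding:  # hypothetical record for one data point
    value: str
    canonical_checked: bool = False
    disproving_searches: int = 0


@dataclass
class Competitor:  # hypothetical record for one competitor
    name: str
    level: int
    mechanism: str
    efficacy: Finding
    safety: Finding


def is_researched(finding):
    """Placeholders never count; an absence claim counts only once tested."""
    value = finding.value.strip()
    if value.lower() in PLACEHOLDERS:
        return False
    if value == NOT_PUBLIC:
        return finding.canonical_checked and finding.disproving_searches >= 1
    return True


def meets_level(c):
    """Levels 1-2 need efficacy and safety; Levels 3-4 need a mechanism."""
    if c.level <= 2:  # assumption: same test for Level 2 as for Level 1
        return is_researched(c.efficacy) and is_researched(c.safety)
    return c.mechanism.strip().lower() not in PLACEHOLDERS


def check_stop(subject_findings, competitors, budget_reached):
    """Return (stop, names of competitors still short of their level)."""

    def covered(levels, percent):
        group = [c for c in competitors if c.level in levels]
        done = sum(meets_level(c) for c in group)
        # Integer comparison avoids rounding at the 90% boundary.
        # Assumption: an empty group (0 >= 0) counts as covered.
        return done * 100 >= percent * len(group)

    targets_met = (
        all(is_researched(f) for f in subject_findings)
        and covered({1}, 100)
        and covered({2}, 90)
        and covered({3, 4}, 100)
    )
    gaps = [c.name for c in competitors if not meets_level(c)]
    return targets_met or budget_reached, gaps
```

With ten Level 2 competitors, nine researched meets the target, and the tenth
still appears in the returned gaps.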

## Approach

If a subagent tool is available, use it for parallel research; if none exists,
run the same research yourself. How you organize the work is up to you: by
category, by threat level, by data source, or whatever split suits this
landscape.

When spawning subagents:

- Give each one the content of `references/00-research-standards.md`
- Pass the ACTUAL list of competitors to research (not placeholders) and the
  subject asset profile, and give one subagent the subject asset itself
- Have them end each file with an `## Anomalies` section holding their
  `anomaly_flags`, and list any PDFs worth downloading
- Tell them which sources to use (see Sources below)
- Have them write findings to markdown files in `<workdir>/waypoints/`
  (e.g. `research-level1-[target].md`). Without subagents, write the same files
  yourself
- Spawn multiple at once for parallel execution where the tooling allows
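
One way to assemble such a brief is sketched here. The function name, its
parameters, the section headings (other than `## Anomalies`), the wording and
the placeholder test are all assumptions, and the call that spawns the
subagent is omitted because it depends on the tooling.

```python
from pathlib import PurePosixPath


def build_brief(standards, subject_profile, competitors, sources,
                workdir, level, target):
    """Hypothetical helper: return (output path, brief) for one subagent.

    `standards` is the text of references/00-research-standards.md.
    """
    # Assumption: bracketed names and TBD/Unknown are treated as placeholders.
    bad = [c for c in competitors
           if c.startswith("[") or c.lower() in {"tbd", "unknown"}]
    if not competitors or bad:
        raise ValueError("pass the actual list of competitors")

    output = (PurePosixPath(workdir) / "waypoints"
              / f"research-level{level}-{target}.md")
    # Assumption: headings and wording below are illustrative.
    sections = [
        standards,
        "## Subject asset\n" + subject_profile,
        "## Competitors\n" + "\n".join(f"- {c}" for c in competitors),
        "## Sources\n" + "\n".join(f"- {s}" for s in sources),
        f"Write findings to {output}. End the file with an `## Anomalies` "
        "section holding your `anomaly_flags`, and list any PDFs worth "
        "downloading.",
    ]
    return str(output), "\n\n".join(sections)


# Hypothetical inputs, for illustration only.
path, brief = build_brief("(standards text)", "(profile text)",
                          ["Drug A", "Drug B"], ["PubMed", "ChEMBL"],
                          "/tmp/run", 1, "targetx")
print(path)  # /tmp/run/waypoints/research-level1-targetx.md
```

Failing on an empty or placeholder list catches the mistake before any budget
is spent on the subagent.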

## Sources

- ChEMBL: Drug details, mechanism, target information
- Trial registry: Trial design, endpoints, results
- FDA documents (web search on accessdata.fda.gov, then fetch): Approved
  drug labels, safety information
- PubMed: Published efficacy and safety data
- Web search: Gap filling, conference data, recent news
- Licensed data, where the user has it: Pipeline and competitor data

## Outputs

1. Complete the research, including any subagents
2. Read the research files and consolidate them into
   `waypoints/findings.json` (schema in `waypoint-schemas.md`), carrying
   every quote, source and anomaly across. Handle any PDFs the subagents
   listed, following Download_Safety
3. Check coverage: if Level 1 or 2 is short of its coverage target and the
   budget allows, run targeted searches
4. **Checkpoint with user** before proceeding to Phase 3
5. Once the user continues, update `waypoints/progress.json`:
   `current_phase="synthesis"`, with any gaps recorded. The user's answer
   decides, even if gaps remain. On an unattended run, stay in `"research"`
   only while Level 1 is under 100% or Level 2 under 90% and the budget allows.
   On any run, once the budget is reached, show the summary and move to
   `"synthesis"` without waiting, with the gaps recorded
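
The phase decision in step 5 has three cases, and the budget overrides the
other two. A minimal sketch, with hypothetical function and parameter
names and coverage given as percentages. In `waypoint-schemas.md`, `gaps` sits
under `coverage` in `findings.json`, and each write to `progress.json` adds to
`iteration_notes`:

```python
def next_phase(budget_reached, attended, user_continued,
               level1_pct, level2_pct):
    """Hypothetical helper: return the next value of current_phase."""
    if budget_reached:
        return "synthesis"  # any run: move on without waiting
    if attended:
        # The user's answer decides, even if gaps remain.
        return "synthesis" if user_continued else "research"
    # Unattended, budget left: keep researching only while below target.
    below_target = level1_pct < 100 or level2_pct < 90
    return "research" if below_target else "synthesis"


def updated_progress(progress, phase, note):
    """Return a copy of the parsed progress.json, other keys unchanged."""
    # Add to `iteration_notes`; never drop or replace what's there.
    notes = progress["iteration_notes"] + " " + note
    return {**progress, "current_phase": phase, "iteration_notes": notes}


# Hypothetical unattended run that hit its budget below target.
phase = next_phase(budget_reached=True, attended=False, user_continued=False,
                   level1_pct=80, level2_pct=95)
progress = {"current_phase": "research", "iteration_notes": "Enumeration done."}
print(updated_progress(progress, phase, "Budget reached; gap: Drug A."))
# {'current_phase': 'synthesis', 'iteration_notes': 'Enumeration done. Budget reached; gap: Drug A.'}
```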
