# Phase 3 — Synthesis

## When

`current_phase == "synthesis"`.

## Objective

Transform research findings into a well-organized competitive map. The
output opens with what the landscape means for the subject asset and sets the
main rivals against it. The rest is a reference document, dense with facts
and written to be read through.

## Output format

**Headed sections of prose and tables**

Write the map as paragraphs under headings, with tables for figures that are read side by side. A paragraph
can say why one fact matters for the next. A stack of bullets can't.

- Paragraphs carry the analysis: the bottom line, the standard of care, each Level 1 or 2 competitor
  (apart from minor standard-of-care drugs), and competitive dynamics. These sections hold no lists. Where
  several points belong together, write them as sentences and say how they connect.
- Tables carry comparisons across drugs: stage, efficacy, safety, dosing, timing.
- Cite in tables as in prose: each figure in a cell carries its own source link.
- Bullets appear in three places only: the "Other programs" lists, Gaps and Sources. Keep each one to one
  or two sentences, and don't nest them.
- Don't split one drug's description into labelled parts ("Efficacy:", "Safety:", "Limitations:"), whether
  as bullets or as one-line paragraphs.
- Check the bullet rules after writing, as described in step 4 under Outputs.
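
The bullet rules above can be checked mechanically. This is a minimal sketch, assuming the map uses the
template's headings (`Other ... programs`, `Gaps`, `Sources`) and that an indented marker means a nested
bullet. The function names and the sample text are hypothetical.

```python
import re

# A list marker: "-", "*" or a number and a dot, followed by a space.
# Group 1 captures any indentation (assumption: indented means nested).
BULLET = re.compile(r"^(\s*)(?:[-*]|\d+\.) ")
HEADING = re.compile(r"^#{1,6} +(.*?)\s*$")


def bullets_allowed(heading):
    """Hypothetical helper: True under the three headings that may hold bullets."""
    is_other = heading.startswith("Other ") and heading.endswith(" programs")
    return is_other or heading in ("Gaps", "Sources")


def stray_bullets(markdown):
    """Hypothetical helper: (line number, line) for each misplaced or nested bullet."""
    found = []
    heading = ""
    for number, line in enumerate(markdown.splitlines(), start=1):
        heading_match = HEADING.match(line)
        if heading_match:
            heading = heading_match.group(1)  # the most recent heading sets the rule
            continue
        bullet = BULLET.match(line)
        if bullet and (bullet.group(1) or not bullets_allowed(heading)):
            found.append((number, line))
    return found


sample = "\n".join([
    "## Bottom line",
    "**As of**: placeholder",  # starts with "**", so it isn't a bullet
    "- stray",
    "## Gaps",
    "- allowed",
    "  - nested",
])
print(stray_bullets(sample))  # [(3, '- stray'), (6, '  - nested')]
```

A check like this finds list markers only. Labelled one-line paragraphs and overlong bullets still need a
read-through. The map itself follows this template: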

```markdown
# [Asset Name] ([Company]): [Stage] [Mechanism] for [Indication]

**As of**: [`researched_on` from findings.json]. A research aid built from the cited sources. It isn't investment, medical or regulatory advice. [If the indication was assumed and not given, say so here.]

## Bottom line
[One or two short paragraphs, about 150 words in all, each statement resting on evidence given further down:
where the subject asset sits in the landscape; the two or three most direct threats and why;
who reaches the market first, and when; which patients remain open; what would change this picture.
This is a reading of the evidence. It isn't a recommendation to invest, license or prescribe.]

## Main rivals against [Asset Name]
[One table. A row for the subject asset, from `subject_asset` in findings.json, then one for each Level 1
competitor: approved drugs first, then the rest by stage, latest first. If the usual first-line treatment
is at Level 2, and so not in this table, add one row for it straight after the subject asset's row, labelled
"Usual first treatment", with figures from findings.json. Use one row even if there are several options,
and name the others in it. That treatment stays at Level 2, and other Level 2 drugs stay out of the table. Two
groups of Level 1 programs get one row per group instead of one per program, placed by the group's latest stage:
same-target programs that haven't reached Phase 2, and programs confined to one country outside the US and
EU, under review or in trials there only, and approved nowhere for the indication. A program under FDA or
EMA review, or in trials in the US or EU, keeps its own row and paragraph. A group's row names every
program in it with its company and stage; their cited figures go in the Pipeline table.
Columns: stage in the indication (with region) and next milestone; efficacy on the endpoint
that matters, with trial and population; safety; dosing and route; timing against the subject asset:
ahead of, level with or behind it in development, on stage and stated milestones. Take the last column
from `timeline` in findings.json. It places drugs by development timing only, never by efficacy or
safety: follow "Comparing across trials" below. Write "Not publicly available" in a cell only where
findings.json does.]

## Standard of Care Context
[One or two paragraphs: what does the current standard of care (SOC) achieve? What percentage of patients
reach treatment goals? What are the key unmet needs?]

## [Category 1 - e.g., "First-Line Therapies" or "EGFR-mutant"]
[One or two sentences on what this category means for the subject asset. If three or more of its Level 2
drugs get a paragraph, follow with a table of those drugs. Columns: drug, class and company; stage; key
figure, with trial and population; what sets it apart. Source links in the cells.]

### [Drug Name] (Generic), [Drug Class], [Company]
[One paragraph for each Level 1 or 2 drug, with two exceptions. Minor standard-of-care drugs get a bullet
under "Other programs" instead. The two groups with a group row in the Main rivals table get one paragraph
per group, naming every program with its company and stage. In a drug's paragraph: a sentence on mechanism;
key efficacy and safety, following "Where the figures go" below; major limitations; and last, how it
compares with the subject asset. Source links inline.]

### Other [Category 1] programs
- [Minor standard-of-care drugs, as defined below, and any marketed drug at Level 3 or 4. One bullet each, one
  or two sentences: Drug Name (Company), mechanism, and the one point that matters. Source links inline.
  Level 3 and 4 programs still in development go in the Pipeline table instead. Leave this heading out if
  there are none.]

## [Category 2]
[Same shape]

## Adjacent Mechanisms
[Different targets competing for the same patients. Same shape as the categories above.]

## Pipeline
[One table, latest stage first. Columns: drug and company; mechanism; stage; key data; timeline. A program
described above gets a row with its name and stage only, unless it is in a group row of the Main rivals
table: then its row carries its cited figures. Source links in the cells.]

## Withdrawn/Failed
[One table. Columns: drug and company; what happened and why; lesson for the subject asset. Source links in
the cells.]

## Competitive Dynamics
[A short paragraph on each of these three.]

**Temporal projection**: What will the landscape look like at the subject asset's likely launch?

**Combination threats**: Which multi-target approaches could change the competitive picture?

**Emerging threats**: Which novel modalities or approaches could enter?

## Gaps
[What couldn't be found, verified or searched, and the anomaly flags that affect the reader: facts, sources and
competitors. Notes about the run itself (which tools or connectors were available, whether it was
unattended, what was or wasn't downloaded) go in `iteration_notes` in progress.json. Mention one here
only in two cases. Where it limits a stated fact, add a clause beside that fact. Where it limits how
completely competitors were searched, say which registries, regions or kinds of source weren't covered and
what the list may therefore miss. One flat list, with like gaps grouped into one bullet.]

## Sources
[Numbered sources: reference-list citations and licensed records only. Don't repeat sources already linked
inline. Leave the section out if there are none.]
```
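
The row order of the Main rivals table has the most rules in the template, so here is one way to sketch it.
The `Program` fields, the stage labels and their ranking, the group labels and the drug names are all
hypothetical, not the schema of findings.json. The template doesn't say where a program that fits both
groups goes, and the sample has none.

```python
from dataclasses import dataclass

# Assumed stage labels; a lower rank means a later stage.
STAGE_RANK = {"approved": 0, "under review": 1, "phase 3": 2,
              "phase 2": 3, "phase 1": 4, "preclinical": 5}


@dataclass
class Program:
    """Hypothetical record; the field names are illustrative."""
    name: str
    level: int
    stage: str
    usual_first: bool = False  # a usual first-line option
    same_target: bool = False
    # Confined to one country outside the US and EU.
    one_country: bool = False
    # Under FDA or EMA review, or in trials in the US or EU.
    us_eu: bool = False


def group_of(program):
    """Return the group row's label, or None if the program keeps its own row."""
    if program.us_eu:
        return None  # keeps its own row and paragraph
    if program.same_target and STAGE_RANK[program.stage] > STAGE_RANK["phase 2"]:
        return "Early same-target programs"
    if program.one_country and program.stage != "approved":
        return "Single-country programs"
    return None


def rival_rows(subject, programs):
    """Row labels for the Main rivals table, in order."""
    rows = [subject]
    first = [p.name for p in programs if p.usual_first and p.level == 2]
    if first:  # one row, however many options there are
        rows.append("Usual first treatment: " + ", ".join(first))

    ranked, groups = [], {}
    for program in programs:
        if program.level != 1:
            continue  # other Level 2 drugs, and Levels 3 and 4, stay out
        group = group_of(program)
        if group is None:
            ranked.append((STAGE_RANK[program.stage], program.name))
        else:
            groups.setdefault(group, []).append(program)

    for label, members in groups.items():
        latest = min(STAGE_RANK[m.stage] for m in members)  # latest stage in the group
        ranked.append((latest, label + ": " + ", ".join(m.name for m in members)))

    ranked.sort(key=lambda row: row[0])  # approved first, then latest stage first
    return rows + [label for _, label in ranked]


programs = [
    Program("Drug A", 1, "phase 3"),
    Program("Drug B", 1, "approved"),
    Program("Drug C", 2, "approved", usual_first=True),
    Program("Drug D", 2, "approved"),
    Program("Drug E", 1, "phase 1", same_target=True),
    Program("Drug F", 1, "preclinical", same_target=True),
    Program("Drug G", 1, "under review", one_country=True),
]
for row in rival_rows("Subject asset", programs):
    print(row)
```

In this example Drug D is left out, Drug C sits straight under the subject asset, and Drug G's group row
lands between the approved Drug B and the Phase 3 Drug A.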

## Organizational frameworks

Choose the framework based on how the disease is treated:

**By Line of Therapy** (chronic diseases with escalation: gout, RA):

- Organize: 1L → 2L → 3L → Pipeline
- Shows the treatment ladder and where the subject asset fits

**By Patient Segment** (oncology with biomarkers):

- Organize: EGFR-mutant, ALK-positive, KRAS G12C, etc.
- Competition occurs within segments

**By Mechanism Class** (rare disease, multiple approaches):

- Organize: Small molecule, mAb, gene therapy, etc.
- Compare approaches to the same endpoint

Apply `references/04-writing-style.md`.

**Length**: as a guide, keep the map under about 3,500 words, not counting Sources. Don't drop a competitor
or a cited figure to get there. Save words by not repeating in a paragraph what a table already shows, by
keeping Level 3 and 4 programs and minor standard-of-care drugs to their one bullet or row, and by leaving out
background the reader already knows.
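
A rough count is enough for this guide. The sketch below assumes `## Sources` is the last section, as in the
template, and counts a word as any whitespace-separated token with a letter or digit in it. The function
name is hypothetical.

```python
import re

WORD_GUIDE = 3500  # a guide, not a hard limit


def words_excluding_sources(markdown):
    """Hypothetical helper: approximate word count of everything before Sources."""
    # Assumption: Sources is the last section, so everything after its heading is dropped.
    body = re.split(r"^## Sources\s*$", markdown, maxsplit=1, flags=re.MULTILINE)[0]
    # Tokens made only of markup ("##", "|", "-") have no letter or digit and aren't counted.
    return sum(1 for token in body.split() if re.search(r"[^\W_]", token))


sample = "## Gaps\n- None found.\n| A | B |\n## Sources\n1. A record."
count = words_excluding_sources(sample)
print(count, count <= WORD_GUIDE)  # 5 True
```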

## Content requirements

**For each marketed competitor at Level 1 or 2** (one paragraph of 3-6 sentences):

1. Mechanism (1 sentence)
2. Efficacy with SPECIFIC NUMBERS (see "Where the figures go")
3. Safety with INCIDENCE RATES (see "Where the figures go")
4. Limitations (who can't use it, where it falls short)
5. Positioning (when physicians use it)

**Where the figures go**: if a drug has a row in the Main rivals table or a category table, don't repeat that
row's figures in its paragraph. Say what they mean for the subject asset, and add only figures that the row
leaves out, such as durability, a subgroup or another adverse event rate. If it has no such row, its
paragraph carries all the figures. A program in a group row of the Main rivals table is the exception: its
figures go in its Pipeline table row, not in the group's paragraph.
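
The three cases can be sketched as one function. The function name, its parameters and the figure labels are
hypothetical, and figures are treated as plain labels for illustration.

```python
def place_figures(figures, row_figures=None, in_group_row=False):
    """Hypothetical helper: which figures go in the paragraph or the Pipeline row.

    row_figures lists what the drug's own row in the Main rivals table or a
    category table already shows; None means it has no such row.
    """
    if in_group_row:
        # The exception: everything goes in the Pipeline table row.
        return {"paragraph": [], "pipeline_row": list(figures)}
    if row_figures is None:
        # No table row, so the paragraph carries all the figures.
        return {"paragraph": list(figures), "pipeline_row": []}
    # The paragraph adds only what the row leaves out.
    extra = [figure for figure in figures if figure not in row_figures]
    return {"paragraph": extra, "pipeline_row": []}


figures = ["response rate", "adverse event rate", "durability"]
placed = place_figures(figures, row_figures=["response rate", "adverse event rate"])
print(placed)  # {'paragraph': ['durability'], 'pipeline_row': []}
```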

**Minor standard-of-care drugs** (one bullet of 1-2 sentences under "Other programs", in place of a paragraph
and a category table row; the usual first treatment also keeps its row in the Main rivals table): marketed
Level 2 drugs that are there only as baseline standard of care, such as older generics, and that the
subject asset is unlikely to be compared with or to replace. If unsure, write the paragraph.

**For each competitor at Level 3 or 4** (marketed: one bullet of 1-2 sentences; in development: one row in
the Pipeline table; withdrawn or failed: see below):

- Mechanism, stage, and the one point that matters

**For pipeline programs at Level 1 or 2** (one paragraph: 2-3 sentences late-stage, 1-2 early-stage, or its group's
paragraph if it is in a group row of the Main rivals table; every pipeline program also gets a row in the
Pipeline table):

- Mechanism, stage, key data, differentiation, timeline

**For withdrawn or failed programs, at any level** (one row in the Withdrawn/Failed table, and no paragraph of
their own):

- What happened, why, and the lessons for the subject asset
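
Taken together, these rules map a program's level and status to where it is described. This is a minimal
sketch with hypothetical names: the status labels, the flags and the returned strings are assumptions. It
leaves out rows in the Main rivals and category tables, which follow their own rules in the template.

```python
def placement(level, status, minor_soc=False, in_group_row=False):
    """Hypothetical helper. status is "marketed", "pipeline" or "withdrawn" (assumed labels)."""
    if status == "withdrawn":  # withdrawn or failed, at any level
        return ["Withdrawn/Failed row"]
    if status == "pipeline":
        if level >= 3:
            return ["Pipeline row"]
        paragraph = "group paragraph" if in_group_row else "own paragraph"
        return [paragraph, "Pipeline row"]
    if status == "marketed":
        # "Minor standard of care" is defined for Level 2 only; if unsure, pass False.
        if level >= 3 or (level == 2 and minor_soc):
            return ["Other programs bullet"]
        return ["own paragraph"]
    raise ValueError(f"unknown status: {status}")


print(placement(2, "marketed", minor_soc=True))     # ['Other programs bullet']
print(placement(1, "pipeline", in_group_row=True))  # ['group paragraph', 'Pipeline row']
```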

**Comparing across trials**:

- Give every efficacy and safety figure with its trial, population, line of
  therapy and comparator
- Only a head-to-head trial supports saying that one drug outperforms
  another. Where the figures come from separate trials, say so, name the
  differences that matter (population, prior therapy, endpoint definition,
  length of follow-up) and don't rank the drugs on them. "Ahead of" or
  "behind" the subject asset refers to development timing, not to efficacy
  or safety
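
One way to sketch this rule is to test for a head-to-head pair first and otherwise list the differences to
name. The `Figure` record, its fields and all the sample values are hypothetical. It assumes a pair is
head-to-head when both figures come from one trial and one drug is the other's comparator.

```python
from dataclasses import dataclass


@dataclass
class Figure:
    """Hypothetical record: one figure with the context it is reported with."""
    drug: str
    trial: str
    population: str
    line: str
    comparator: str
    prior_therapy: str
    endpoint: str
    follow_up: str


def head_to_head(a, b):
    """Assumed test: same trial, and one drug is the other's comparator."""
    return a.trial == b.trial and (a.comparator == b.drug or b.comparator == a.drug)


def differences_to_name(a, b):
    """Fields that differ between two figures and should be stated in the text."""
    fields = ("population", "prior_therapy", "endpoint", "follow_up")
    return [field for field in fields if getattr(a, field) != getattr(b, field)]


first = Figure("Drug A", "Trial 1", "adults", "2L", "placebo", "one prior", "E1", "6 months")
second = Figure("Drug B", "Trial 2", "adults", "2L", "placebo", "any", "E1", "12 months")
print(head_to_head(first, second))         # False
print(differences_to_name(first, second))  # ['prior_therapy', 'follow_up']
```

A `True` from `head_to_head` only means the design allows the comparison. The trial's result still has to
support the claim.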

**Describe each program once**, in the section where it matters most. Elsewhere
refer to it by name, with only the point that section adds.

**Required sections**:

- Bottom line
- Main rivals against the subject asset, as one table
- SOC baseline context (what current treatment achieves)
- Adjacent targets (REQUIRED: different targets, same clinical outcome)
- Temporal projection (landscape at expected launch)
- Combination threat analysis
- Withdrawn or failed programs, with the lessons for the subject asset (say so
  if none were found)
- Gaps (say so if there are none)
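
A presence check for these sections might look like the sketch below. It assumes the map keeps the template's
headings and bold labels word for word, and the function name is hypothetical.

```python
# Assumption: each required section starts a line with the template's own text.
REQUIRED_STARTS = [
    "## Bottom line",
    "## Main rivals against",
    "## Standard of Care Context",
    "## Adjacent Mechanisms",
    "**Temporal projection**",
    "**Combination threats**",
    "## Withdrawn/Failed",
    "## Gaps",
]


def missing_sections(markdown):
    """Hypothetical helper: required starts that no line of the map begins with."""
    lines = markdown.splitlines()
    return [start for start in REQUIRED_STARTS
            if not any(line.startswith(start) for line in lines)]


draft = "\n".join(REQUIRED_STARTS[:-1])  # a draft outline with Gaps left off
print(missing_sections(draft))  # ['## Gaps']
```

This confirms that a heading exists, not that the section under it says anything useful.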

## Citation rules

- Use inline markdown links: `[claim text](source_url)`
- Take `source_url` directly from findings.json. Don't fabricate URLs
- For licensed data, cite by number in the Sources list and say in the text
  that the figure is licensed data
- Link key claims: efficacy numbers, safety warnings, approval dates
- If a finding lacks a source, leave it out or state it in Gaps as unverified.
  Don't present it as fact
- Label launch timing and other projections as estimates, and say what they
  rest on. Only stated dates are facts
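
The rule against fabricated URLs can be checked by comparing the map's links with the findings. This is a
minimal sketch that collects each `source_url` string at any depth in findings.json. The
function names and the example.org URLs are hypothetical.

```python
import re

# An inline link target, allowing one level of parentheses inside the URL.
LINK = re.compile(r"\]\(((?:[^\s()]|\([^\s()]*\))+)\)")


def source_urls(node):
    """Hypothetical helper: collect every source_url string from parsed JSON."""
    urls = set()
    if isinstance(node, dict):
        for key, value in node.items():
            if key == "source_url" and isinstance(value, str):
                urls.add(value)
            else:
                urls |= source_urls(value)
    elif isinstance(node, list):
        for item in node:
            urls |= source_urls(item)
    return urls


def unsourced_links(markdown, findings):
    """Hypothetical helper: link targets in the map that the findings don't hold."""
    known = source_urls(findings)
    return [url for url in LINK.findall(markdown) if url not in known]


# Sample data, not the layout of findings.json.
findings = [{"source_url": "https://example.org/a(1)"}]
text = "[claim one](https://example.org/a(1)) and [claim two](https://example.org/b)"
print(unsourced_links(text, findings))  # ['https://example.org/b']
```

An empty result means every link came from the findings. It doesn't show that each link supports the claim it
is attached to.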

## Outputs

1. Read `waypoints/enumeration.json` and `waypoints/findings.json`
2. Choose the organizational framework, based on how the indication is treated
3. Write `<workdir>/waypoints/competitive_map.md`
4. Search the written file for lines that start with a list marker: `-`, `*` or a number and a dot, each
   followed by a space. Lines that start with `**`, such as "As of", aren't bullets. Rewrite every bullet
   outside "Other programs", Gaps and Sources as sentences or a table row, then search again until none
   are left. Don't skip this step: first drafts usually have some
5. Update `waypoints/progress.json`, keeping the notes already in `iteration_notes`:
   ```json
   {
     "complete": true,
     "output_file": "competitive_map.md",
     "current_phase": "synthesis",
     "iteration_notes": "[the notes so far, with this phase's added]"
   }
   ```
6. Send the report path and a one-paragraph headline to the user. If the user
   asked for the map itself as the reply, send the file's text word for word
   instead. Don't reformat it, and don't break its paragraphs into lists. If the user
   asks for changes, set `complete` back to false until they're written
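
Steps 5 and 6 both edit progress.json, and the earlier notes have to survive. A minimal sketch follows,
assuming `iteration_notes` is a single string, that notes are joined with a newline, and that any other keys
in the file should be kept. The function names and sample notes are hypothetical.

```python
import json
import tempfile
from pathlib import Path


def update_progress(workdir, changes, note):
    """Hypothetical helper: merge changes into progress.json and append a note."""
    path = Path(workdir) / "waypoints" / "progress.json"
    progress = json.loads(path.read_text(encoding="utf-8"))
    progress.update(changes)  # keys not named in changes are kept
    earlier = progress.get("iteration_notes", "")  # assumption: one string
    progress["iteration_notes"] = f"{earlier}\n{note}" if earlier else note
    path.write_text(json.dumps(progress, indent=2) + "\n", encoding="utf-8")
    return progress


def finish_synthesis(workdir, note):
    """Step 5: mark the phase complete, keeping the notes so far."""
    changes = {
        "complete": True,
        "output_file": "competitive_map.md",
        "current_phase": "synthesis",
    }
    return update_progress(workdir, changes, note)


# Usage, in a throwaway directory.
with tempfile.TemporaryDirectory() as workdir:
    waypoints = Path(workdir) / "waypoints"
    waypoints.mkdir()
    start = {"complete": False, "iteration_notes": "earlier note"}
    (waypoints / "progress.json").write_text(json.dumps(start), encoding="utf-8")

    finished = finish_synthesis(workdir, "synthesis note")
    reopened = update_progress(workdir, {"complete": False}, "revision note")  # step 6: changes requested
    print(finished["complete"], reopened["complete"])  # True False
```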
