# Writing Style

Write in the style of an industry-trained analyst presenting the facts clearly and completely.

Lead each section with the finding, give exact figures with their comparator and population, say plainly what is unknown, and put comparisons in tables.

# Citation Standards

## Inline Citation Format

**Use inline markdown links for all factual claims:**

```markdown
[descriptive claim text](source_url)
```

**Examples:**
- `[Drug] achieved [X% responder rate vs Y% on placebo](https://pubmed.ncbi.nlm.nih.gov/<PMID>/)`
- `Phase 3 [[TRIAL] trial (<NCT ID>)](https://clinicaltrials.gov/study/<NCT ID>)`

**One claim per link:** each number, date or status carries the link of the source
that states it, and the linked words say no more than that source does. When a
sentence combines facts from several sources, link each fact separately. Write
an inference or calculation of your own as your own ("this implies…", "by our
arithmetic…"), outside the link and not straight after it, so it is not read as
the source's claim.
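
The rule that each number carries its own link can be spot-checked mechanically. This is a minimal sketch, assuming drafts use plain `[text](url)` links with no spaces or parentheses in the URL; the function name `unlinked_numbers` and the sample sentence and URL are hypothetical.

```python
import re

# [text](url), allowing one level of nested brackets such as [[TRIAL] trial](url).
# Assumption: URLs contain no spaces or closing parentheses.
LINK = re.compile(r"\[(?:[^\[\]]|\[[^\[\]]*\])*\]\([^)\s]+\)")
REF_MARKER = re.compile(r"\[[0-9]+\]")  # numbered reference markers such as [1]
NUMBER = re.compile(r"[0-9]+(?:[.,][0-9]+)*%?")


def unlinked_numbers(sentence):
    """Hypothetical helper: return numbers that sit outside every inline link."""
    outside = LINK.sub(" ", sentence)       # drop linked text and its URL
    outside = REF_MARKER.sub(" ", outside)  # a marker like [1] is not itself a figure
    return NUMBER.findall(outside)


# Hypothetical sentence: the enrollment is linked, the year is not.
sample = "Enrollment was [200 patients](https://a.example/pr), and readout is expected in 2026."
print(unlinked_numbers(sample))  # ['2026']
```

Treat each hit as a prompt for review rather than an error: your own arithmetic and figures cited by reference number will also be listed.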

## When to Use Inline Links vs Reference Lists

**Prefer inline markdown links** for:
- Quantitative data that readers may want to verify immediately
- Clinical trial results and endpoints
- Regulatory approvals and dates
- Competitive claims about stage, timing, or efficacy

**Use numbered reference lists [1], [2]** only when at least one of these applies:
- The same source is cited 5+ times (define it once, then refer to it by number)
- A single claim rests on multiple sources
- The URL is longer than 150 characters and would break the reading flow
- The source is a licensed database record with no public URL (list the database name, record ID and access date in Sources, and say in the text that the figure is licensed data)
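
The four conditions above can be sketched as a single check. The thresholds (5 citations, 150 characters) come from the list; the `Citation` fields, the function name and the sample URL are hypothetical, and representing a licensed record as `url=None` is an assumption.

```python
from dataclasses import dataclass
from typing import Optional


@dataclass
class Citation:
    """Hypothetical record of how one source is used in a draft."""
    url: Optional[str]          # assumption: None marks a licensed record with no public URL
    times_cited: int = 1        # uses of this source across the document
    sources_for_claim: int = 1  # sources supporting the claim at hand


def numbered_allowed(citation):
    """Return True when a numbered reference is permitted instead of an inline link."""
    if citation.url is None:
        return True
    return (
        citation.times_cited >= 5
        or citation.sources_for_claim > 1
        or len(citation.url) > 150
    )


print(numbered_allowed(Citation("https://a.example/pr")))                 # False
print(numbered_allowed(Citation("https://a.example/pr", times_cited=5)))  # True
```

The check answers whether a numbered reference is permitted, not whether it is required; an inline link stays the default wherever a public URL exists.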

## URL Best Practices

**Link specificity:**
- ClinicalTrials.gov: Link directly to the study page by its NCT number
  - Good: `https://clinicaltrials.gov/study/<NCT ID>`
  - Bad: `https://clinicaltrials.gov` (homepage)

- PubMed: Use the PubMed ID (PMID) link format
  - Good: `https://pubmed.ncbi.nlm.nih.gov/<PMID>/`
  - Avoid: DOI redirects when a PubMed ID is available

- Company materials: Link to the specific press release or presentation
  - Good: `https://www.company.example/news/company-announces-phase-3-results`
  - Bad: `https://www.company.example` (requires navigation)

- Patents: Use Google Patents for accessibility
  - Good: `https://patents.google.com/patent/<publication number>`
  - Alternative: USPTO link if needed for official text
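
The identifier-based patterns above can be built from the ID itself, which avoids falling back to a homepage. This is a minimal sketch: the URL templates come from the list, while the function names, the ID format checks and the sample IDs are assumptions for illustration.

```python
import re


def _require(pattern, value, label):
    """Hypothetical helper: reject identifiers that do not match the expected shape."""
    if not re.fullmatch(pattern, value):
        raise ValueError(f"not a valid {label}: {value!r}")
    return value


def trial_url(nct_id):
    # NCT numbers are "NCT" followed by eight digits.
    return "https://clinicaltrials.gov/study/" + _require(r"NCT[0-9]{8}", nct_id, "NCT ID")


def pubmed_url(pmid):
    # PMIDs are numeric; the trailing slash follows the format above.
    return "https://pubmed.ncbi.nlm.nih.gov/" + _require(r"[0-9]+", pmid, "PMID") + "/"


def patent_url(number):
    # Assumption: two-letter office code, digits, optional kind code such as B2.
    pattern = r"[A-Z]{2}[0-9]+(?:[A-Z][0-9]?)?"
    return "https://patents.google.com/patent/" + _require(pattern, number, "publication number")


print(trial_url("NCT00000000"))  # placeholder ID, not a real citation
```

A well-formed URL does not prove that the record exists, so open each link before citing it.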

## Citation Discipline: When to Cite

**ALWAYS cite (inline link, or reference number where a reference list is allowed):**
- Quantitative data (patient numbers, efficacy metrics)
- Clinical endpoints and results (response rates, mean changes, p-values)
- Development status (who is developing what, and at what stage)
- Publicly reported sales and market share
- Dates and timelines (approval years, trial completion estimates)
- Patent numbers and expiry dates
- Safety data (adverse event rates, discontinuation rates, boxed or "black box" warnings)

**DON'T cite:**
- General medical knowledge (e.g., "Phase 3 trials are larger than Phase 2")
- Your own analytical interpretations
- Mathematical calculations you perform from cited data (cite the inputs, not the calculation)
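
"Cite the inputs, not the calculation" can be illustrated with a placebo-adjusted difference. In this sketch the function name, sentence templates, figures and URL are all hypothetical, and placing the calculation in its own paragraph is one assumed way to keep it apart from the link.

```python
def placebo_adjusted_text(drug_pct, placebo_pct, url):
    """Hypothetical helper: link the reported inputs, leave the derived figure unlinked."""
    cited = f"The responder rate was [{drug_pct:g}% vs {placebo_pct:g}% on placebo]({url})."
    difference = round(drug_pct - placebo_pct, 1)  # percentage points, not percent
    own = f"By our arithmetic, the placebo-adjusted difference is {difference:g} percentage points."
    return cited + "\n\n" + own  # blank line keeps the calculation apart from the link


# Hypothetical figures and URL, for illustration only.
text = placebo_adjusted_text(45.0, 30.0, "https://a.example/results")
print(text)
```

The two reported rates sit inside the link, while the derived 15 points carries no link and is marked as the analyst's own.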

## Citation Quality Hierarchy

Follow the source priority in `00-research-standards.md`, so research and writing resolve conflicts the same way.

## Handling Conflicting Sources

When sources disagree, cite both and explain:

```markdown
The press release reports [200 patients](source1), while ClinicalTrials.gov shows [180 enrolled](source2).
The registry figure of 180 is used because [reason, per the source priority].
```

## Clinical Trial Citations

**Format for trial references:**
- Include the NCT number as a clickable link
- Add the trial name or acronym if available
- Example: `Phase 3 [[TRIAL] trial (<NCT ID>)](https://clinicaltrials.gov/study/<NCT ID>)`

**When citing trial results:**
- Link to publication if published
- Link to ClinicalTrials.gov if results posted there
- Link to company press release if that's the only source
- Example: "[[TRIAL] trial](https://pubmed.ncbi.nlm.nih.gov/<PMID>/) showed an X% responder rate vs Y% on placebo"
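
The source choices above can be sketched as a fallback chain. Reading the list order as a priority order is an assumption (`00-research-standards.md` governs real conflicts), and the function name, parameters, trial name and URL are hypothetical.

```python
def result_claim(trial, claim, publication=None, registry=None, press_release=None):
    """Hypothetical helper: link a trial result to the first available source."""
    # Assumption: publication, then registry results, then press release.
    for url in (publication, registry, press_release):
        if url:
            # The link wraps the result itself, so the figures carry the citation.
            return f"The {trial} trial showed [{claim}]({url})"
    raise ValueError(f"no citable source for {trial}")


# Hypothetical trial whose only source is a press release.
line = result_claim(
    "EXAMPLE-1",
    "an X% responder rate vs Y% on placebo",
    press_release="https://a.example/news/results",
)
print(line)
```

Raising an error when no source exists keeps an uncited result out of the draft.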

## Quality Checks Before Finalizing

Before submitting your analysis, verify:

- [ ] Every quantitative claim is cited to its specific source (not a homepage), inline or by reference number
- [ ] Every therapy in development has its stage and trial ID cited
- [ ] All approval dates and timelines are cited
- [ ] Clinical endpoints and efficacy data link to trials or publications
- [ ] URLs are specific (not homepages) and functional
- [ ] Conflicting sources are acknowledged and resolved
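
Two of these checks (homepage links, and a stage given without a trial ID) lend themselves to a rough first pass. This sketch assumes a homepage is a URL with no path or query and that a stage and its NCT number appear on the same line; the function name `lint` and the sample draft are hypothetical.

```python
import re
from urllib.parse import urlparse

URL = re.compile(r"\]\((https?://[^)\s]+)\)")  # destination of an inline link
PHASE = re.compile(r"\bPhase [1-4]", re.IGNORECASE)
NCT = re.compile(r"NCT[0-9]{8}")


def lint(draft):
    """Hypothetical helper: return (line number, issue) pairs for manual review."""
    issues = []
    for number, line in enumerate(draft.splitlines(), start=1):
        for url in URL.findall(line):
            parts = urlparse(url)
            # Assumption: no path and no query string means a homepage.
            if parts.path in ("", "/") and not parts.query:
                issues.append((number, "homepage link"))
        # Assumption: the stage and its trial ID share a line.
        if PHASE.search(line) and not NCT.search(line):
            issues.append((number, "stage without trial ID"))
    return issues


draft = "Drug X is in Phase 3.\nSee [the registry](https://clinicaltrials.gov)."
print(lint(draft))  # [(1, 'stage without trial ID'), (2, 'homepage link')]
```

It does not fetch URLs or judge whether a source supports a claim, so those items still need a manual read.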

## Common Citation Mistakes to Avoid

**DON'T:**
- Write "Studies show..." without naming them (which studies? cite them)
- Write "Drug X is in Phase 3" without a link (link to the trial registry)
- Write "The drug was approved in 2023" without a link (link to the FDA announcement or label)
- Cite Wikipedia, discussion boards, or other unreliable sources
- Backfill citations after writing (cite as you write)

**DO:**
- "[Drug X's Phase 3 trial (NCT#####)](url) enrolled 200 patients"
- "[FDA approved the drug in June 2023](url) for adult patients"
- Add citations immediately when you extract information from sources
