# Waypoint schemas

All waypoint files live in `<workdir>/waypoints/`. They hold the skill's
resumable state: read them on startup and write them after each phase.
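
A minimal sketch of the startup read. `load_waypoints` is a hypothetical
helper, and treating a missing file as "not written yet" is an assumption.

```python
import json
from pathlib import Path

# The JSON waypoint files described in this document.
WAYPOINT_FILES = ("progress.json", "enumeration.json", "findings.json")


def load_waypoints(workdir):
    """Hypothetical helper: map each file name to its parsed JSON, or None."""
    base = Path(workdir) / "waypoints"
    state = {}
    for name in WAYPOINT_FILES:
        path = base / name
        if path.exists():
            state[name] = json.loads(path.read_text(encoding="utf-8"))
        else:
            # Assumption: a missing file means it has not been written yet.
            state[name] = None
    return state
```

If `state["progress.json"]` is `None`, the run is starting fresh; otherwise
its `current_phase` field shows where the previous run stopped.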

## `progress.json`

Loop control (REQUIRED: write after every phase or revision).

```json
{
  "complete": false,
  "output_file": null,
  "current_phase": "enumeration",
  "iteration_notes": "[running log of what each phase did and the choices made]"
}
```

Append to `iteration_notes` on every write. Never drop or replace existing notes.

When complete:

```json
{
  "complete": true,
  "output_file": "competitive_map.md",
  "current_phase": "synthesis",
  "iteration_notes": "[the notes so far, with this phase's added]"
}
```
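
One way to keep `iteration_notes` append-only is sketched here.
`write_progress` is a hypothetical helper; joining notes with a newline is
an assumption.

```python
import json
import os
from pathlib import Path


def write_progress(workdir, phase, note, complete=False, output_file=None):
    """Hypothetical helper: rewrite progress.json, keeping earlier notes."""
    path = Path(workdir) / "waypoints" / "progress.json"
    path.parent.mkdir(parents=True, exist_ok=True)

    # Carry forward whatever notes are already on disk.
    notes = ""
    if path.exists():
        notes = json.loads(path.read_text(encoding="utf-8"))["iteration_notes"]

    progress = {
        # Set back to false if the user asks for changes, until they're written.
        "complete": complete,
        "output_file": output_file,
        "current_phase": phase,
        # Assumption: notes are separated by newlines.
        "iteration_notes": f"{notes}\n{note}" if notes else note,
    }

    # Write to a temporary file, then rename it over the real one.
    tmp = path.with_name(path.name + ".tmp")
    tmp.write_text(json.dumps(progress, indent=2), encoding="utf-8")
    os.replace(tmp, path)
    return progress
```

Writing to a temporary file first means a run interrupted mid-write should
leave the previous `progress.json` readable for the next startup.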

## `enumeration.json` (Phase 1)

The subject asset, every competitor found, and a summary by threat level.

```json
{
  "subject_asset": {
    "name": "<asset>",
    "company": "[company]",
    "indication": "[the indication; add (assumed) only if the run chose it]",
    "target": "[primary target]",
    "mechanism": "[mechanism class]",
    "stage": "[development stage in the indication, with region]",
    "key_data": "[headline clinical data]",
    "stated_timeline": "[company-stated milestones, or Not publicly available]",
    "sources": [{"source_url": "[URL]", "source_type": "[type]", "quote": "[verbatim]"}]
  },
  "competitors": [
    {
      "name": "[drug name]",
      "aliases": ["[code name, brand name or a regional partner's name]"],
      "company": "[company]",
      "target": "[target]",
      "mechanism": "[mechanism]",
      "stage": "[stage in the subject asset's indication: Preclinical/Phase I/Phase II/Phase III/Under review/Marketed/Withdrawn/Discontinued]",
      "stage_region": "[region(s) where that stage holds: US, EU, China, Japan, global...]",
      "stage_source_url": "[URL]",
      "other_stages": "[higher stages in other indications or regions, e.g. Marketed in [indication] (EU), or none]",
      "category": "[same_target|target_specific_soc|baseline_soc|adjacent_mechanism|other_pipeline|withdrawn_failed]",
      "threat_level": 1
    }
  ],
  "threat_summary": {
    "level_1": ["drug1", "drug2"],
    "level_2": ["drug3"],
    "level_3": ["drug4"],
    "level_4": ["drug5"]
  },
  "anomaly_flags": ["what failed or couldn't be found, and why it matters"]
}
```
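
`threat_summary` repeats information held in each competitor's
`threat_level`, so it can be derived instead of written by hand. A minimal
sketch, assuming levels run from 1 to 4 as the summary keys suggest;
`build_threat_summary` is a hypothetical helper.

```python
# Allowed values, copied from the "category" field of the schema.
CATEGORIES = {
    "same_target",
    "target_specific_soc",
    "baseline_soc",
    "adjacent_mechanism",
    "other_pipeline",
    "withdrawn_failed",
}


def build_threat_summary(competitors):
    """Hypothetical helper: group competitor names by threat level."""
    # Assumption: threat levels are the integers 1 to 4.
    summary = {f"level_{n}": [] for n in range(1, 5)}
    for comp in competitors:
        if comp["category"] not in CATEGORIES:
            raise ValueError(f"{comp['name']}: unknown category")
        key = f"level_{comp['threat_level']}"
        if key not in summary:
            raise ValueError(f"{comp['name']}: threat_level out of range")
        summary[key].append(comp["name"])
    return summary
```

Rebuilding the summary on each write keeps it consistent with the
`competitors` list after a revision changes a threat level.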

## `findings.json` (Phase 2)

Accumulated research findings, written and updated during the research phase.

```json
{
  "researched_on": "[YYYY-MM-DD, or the first and last day if enumeration and research took several]",
  "subject_asset": {
    "name": "<asset>",
    "stage": "[stage in the indication, with region]",
    "next_milestone": "[company-stated milestone, or Not publicly available]",
    "efficacy": ["[entries in the same shape as a competitor's efficacy]"],
    "safety": "[an object in the same shape as a competitor's safety]",
    "dosing_route": {
      "dose": "[dose and frequency]",
      "route": "[oral/IV/SC/...]",
      "basis": "[approved label or the trial it was used in]",
      "source_url": "[URL]",
      "source_type": "[type]",
      "quote": "[verbatim]"
    },
    "other_sources": [
      {
        "supports": "[field the source backs: stage, next_milestone...]",
        "source_url": "[URL]",
        "source_type": "[type]",
        "quote": "[verbatim]"
      }
    ]
  },
  "landscape": [
    {
      "topic": "[soc_outcomes|unmet_need|combinations|failure_reason]",
      "claim": "[finding]",
      "source_url": "[URL]",
      "source_type": "[type]",
      "quote": "[verbatim]"
    }
  ],
  "competitors": [
    {
      "name": "[drug name]",
      "aliases": ["[code name or brand name]"],
      "company": "[company]",
      "stage": "[stage in the indication, with region; other indications or regions noted separately]",
      "timeline": "[stated milestones, and whether it is ahead of, level with or behind the subject asset in development]",
      "mechanism": "[detailed mechanism of action]",
      "efficacy": [
        {
          "primary_endpoint": "[endpoint]",
          "population": "[population and line of therapy]",
          "comparator": "[comparator]",
          "result": "[specific numbers with CI if available]",
          "trial": "[NCT# or trial name]",
          "head_to_head": "[true/false]",
          "source_url": "[URL]",
          "source_type": "[type]",
          "quote": "[verbatim]"
        }
      ],
      "safety": {
        "trial": "[NCT# or trial name, or the label]",
        "population": "[population and line of therapy]",
        "comparator": "[comparator]",
        "key_aes": [{"ae": "[name]", "incidence": "[X%]"}],
        "black_box": "[true/false/none]",
        "source_url": "[URL]",
        "source_type": "[type]",
        "quote": "[verbatim]"
      },
      "dosing_route": {
        "dose": "[dose and frequency]",
        "route": "[oral/IV/SC/...]",
        "source_url": "[URL]",
        "source_type": "[type]",
        "quote": "[verbatim]"
      },
      "limitations": "[practical barriers, patient populations not served]",
      "positioning": "[line of therapy, typical patient]",
      "commercial": "[if marketed: publicly reported sales or market share]",
      "differentiation_vs_subject": "[how it compares to subject asset]",
      "other_sources": [
        {
          "supports": "[field the source backs: mechanism, limitations, commercial...]",
          "source_url": "[URL]",
          "source_type": "[type]",
          "quote": "[verbatim]"
        }
      ]
    }
  ],
  "coverage": {
    "level_1_researched": 5,
    "level_1_total": 5,
    "level_2_researched": 8,
    "level_2_total": 10,
    "gaps": ["drug X - missing efficacy data"]
  },
  "anomaly_flags": ["what failed or couldn't be found, and why it matters"]
}
```
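
The `coverage` counts can be computed by comparing the two JSON files. A
minimal sketch, assuming names match exactly across files. Following
`02-research.md`, a competitor counts as researched once its entry in
`findings.json` has efficacy and safety data, or "Not publicly available"
where those data are confirmed not public.
`compute_coverage` and the "not researched" and "missing safety data" gap
wording are hypothetical.

```python
def compute_coverage(enumeration, findings):
    """Hypothetical helper: build the coverage object for levels 1 and 2."""
    # Assumption: "name" is identical in both files (aliases are ignored).
    by_name = {comp["name"]: comp for comp in findings["competitors"]}
    coverage = {}
    gaps = []
    for level in (1, 2):
        names = enumeration["threat_summary"][f"level_{level}"]
        # Researched: efficacy and safety are both filled in.
        coverage[f"level_{level}_researched"] = sum(
            bool(by_name.get(n, {}).get("efficacy"))
            and bool(by_name.get(n, {}).get("safety"))
            for n in names
        )
        coverage[f"level_{level}_total"] = len(names)
        for name in names:
            if name not in by_name:
                gaps.append(f"{name} - not researched")
                continue
            if not by_name[name].get("efficacy"):
                gaps.append(f"{name} - missing efficacy data")
            if not by_name[name].get("safety"):
                gaps.append(f"{name} - missing safety data")
    coverage["gaps"] = gaps
    return coverage
```

This only detects absent entries and empty `efficacy` or `safety` fields;
other gaps, such as placeholder text (TBD, Unknown), would need their own
checks.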

For licensed records, follow the `licensed` exception in
`00-research-standards.md` in place of `source_url` and `quote`.
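
Since sourced records share the `source_url`, `source_type` and `quote`
fields, a recursive walk can flag ones with a missing citation. This sketch
assumes a licensed record is marked by `source_type` equal to `licensed`;
the actual rule is the one in `00-research-standards.md`. `find_unsourced`
is a hypothetical helper.

```python
def find_unsourced(node, path="$"):
    """Hypothetical helper: list paths of missing or empty citation fields."""
    missing = []
    if isinstance(node, dict):
        # Assumption: licensed records carry source_type == "licensed".
        if "source_type" in node and node["source_type"] != "licensed":
            for key in ("source_url", "quote"):
                if not node.get(key):
                    missing.append(f"{path}.{key}")
        for key, value in node.items():
            missing.extend(find_unsourced(value, f"{path}.{key}"))
    elif isinstance(node, list):
        for index, item in enumerate(node):
            missing.extend(find_unsourced(item, f"{path}[{index}]"))
    return missing
```

The check keys on `source_type`, so a record that omits that field entirely
is not flagged.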

## `competitive_map.md` (Phase 3)

Final output. Markdown structure is specified in
`references/03-synthesis.md`.
